---
name: mining
description: Where diamonds spawn in Minecraft 1.20.
---

Diamond ore generation peaks at **y ≈ -58** in Minecraft 1.18+. The
pre-1.18 advice of y=11 is obsolete.

Below y=0, the ore is almost always `deepslate_diamond_ore` rather than
`diamond_ore`. Search for both names so neither variant is missed.
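
A minimal sketch of matching both names, assuming nearby blocks are
available as dicts with `name` and `pos` keys. That shape and the
`find_diamond_ores` helper are hypothetical; only the two block names
come from the note above.

```python
# Both variants drop diamonds, so both count as a hit.
DIAMOND_ORES = {"diamond_ore", "deepslate_diamond_ore"}


def find_diamond_ores(blocks):
    """Hypothetical helper: return the position of every diamond ore block.

    Assumes each block looks like {"name": str, "pos": {"x", "y", "z"}}.
    """
    return [block["pos"] for block in blocks if block["name"] in DIAMOND_ORES]
```

An exact match on `diamond_ore` alone would skip the deepslate variant,
which is the one you will mostly find at mining depth.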

An **iron_pickaxe or better is required**: diamond ore mined with a
stone_pickaxe or weaker drops nothing. Craft the iron_pickaxe (3
iron_ingot + 2 sticks at a placed crafting_table) before mining
diamond ore. A diamond_pickaxe is not required.
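
One way to express that check before mining, using the `inventory` list
of `{"name", "count", "slot"}` entries from the bot's `GET /state`. The
`next_step` helper, its `table_placed` argument, and the labels it
returns are hypothetical, not real actions.

```python
# Pickaxes that make diamond ore drop a diamond (iron tier or higher).
DIAMOND_CAPABLE = {"iron_pickaxe", "diamond_pickaxe", "netherite_pickaxe"}

# Crafting recipe for an iron_pickaxe.
IRON_PICKAXE_RECIPE = {"iron_ingot": 3, "stick": 2}


def next_step(inventory, table_placed):
    """Hypothetical helper: pick the next step toward mining diamond ore.

    inventory is a list of {"name", "count", "slot"} entries.
    """
    counts = {}
    for entry in inventory:
        counts[entry["name"]] = counts.get(entry["name"], 0) + entry["count"]
    if any(counts.get(tool, 0) > 0 for tool in DIAMOND_CAPABLE):
        return "mine"
    # Without enough ingredients, crafting cannot start yet.
    if any(counts.get(item, 0) < n for item, n in IRON_PICKAXE_RECIPE.items()):
        return "gather"
    # The recipe only works at a placed crafting_table.
    return "craft" if table_placed else "place_table"
```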

**To descend quickly**, call `go_near` with your current x/z and a
deep y (e.g. `{"pos": {"x": <x>, "y": -55, "z": <z>}}`). The
pathfinder then digs straight down in one action. Don't descend by
calling `mine_block` on stone repeatedly; it wastes turns and pickaxe
durability.
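
A small sketch of building that `go_near` argument from the current
position. The `descend_args` helper is hypothetical, and rounding down
to whole block coordinates assumes the position may arrive as floats.

```python
import math


def descend_args(pos, target_y=-55):
    """Hypothetical helper: go_near arguments for digging straight down."""
    return {
        "pos": {
            # Keep x/z on the current column. floor (not int) gives the
            # right block for negative coordinates: -3.7 is in block -4.
            "x": math.floor(pos["x"]),
            "y": target_y,
            "z": math.floor(pos["z"]),
        }
    }


print(descend_args({"x": 12.5, "y": 64.0, "z": -3.7}))
# {'pos': {'x': 12, 'y': -55, 'z': -4}}
```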

After exhausting a vein, **relocate**: call `go_near` with a position
30+ blocks away horizontally, at the same y, before searching again.
Diamond veins do not cluster, so tunneling the same corridor
repeatedly wastes turns.
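
The relocation target could be computed like this, assuming the same
`go_near` argument shape used for descending. The `relocate_args`
helper, its parameters, and the 32-block default are illustrative
assumptions; only the 30-block minimum comes from the rule above.

```python
MIN_RELOCATE_DISTANCE = 30


def relocate_args(pos, axis="x", distance=32):
    """Hypothetical helper: go_near arguments for moving away from a vein.

    distance may be negative to move the other way along the axis.
    """
    if axis not in ("x", "z"):
        raise ValueError("relocate horizontally: axis must be 'x' or 'z'")
    if abs(distance) < MIN_RELOCATE_DISTANCE:
        raise ValueError("move at least 30 blocks")
    target = dict(pos)  # copy, so y (and the other axis) stay unchanged
    target[axis] += distance
    return {"pos": target}


print(relocate_args({"x": 10, "y": -58, "z": 4}))
# {'pos': {'x': 42, 'y': -58, 'z': 4}}
```

Keeping the same axis and sign across relocations avoids doubling back
over ground you have already searched.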

(This skill is intentionally minimal. It shows what attaching a skill
does: it puts these facts in the agent's context. Edit this file to
add more, or write strategy directly in your `AGENT['system']`
prompt.)
